# diff

The diff pane as a plugin: `/diff` opens a pane beside the transcript with the
session's uncommitted changes, one row per changed file and every file's hunks
beneath, and running it again closes the pane; each toggle leaves
`Diff panel shown` or `Diff panel hidden` in the transcript. Docked in a
terminal, the header says `/diff to close` when it has room and the prompt has
the keyboard. From the first docked open to the end of the session, `/diff`
runs at once even while Claude is working, and the transcript line follows
when the turn ends; without the fullscreen layout `/diff` waits for the turn
to end.

The header, the file list and its toggles stay put while the wheel moves the
hunks under them, three rows a tick. Over a list longer than its eight rows,
the wheel moves the list instead, a file a tick (the plugin answers the pane's
`ui.scroll` itself). Clicking a row puts that file's hunks at the top. The
list also scrolls under the built-in's list keys (`ctrl+up`/`ctrl+down`,
`opt+up`/`opt+down`), and `ctrl+x b` moves on to the next comparison base, as
the built-in's chord does; both work through Buttons that declare the engine's
own actions. The pane refreshes as Claude edits and runs shell commands, and
while it is open it polls the repository's HEAD, so a commit or checkout made
elsewhere shows too.

The main loop's first successful edit of a session opens the pane by itself,
as the built-in panel opens on its first checkpoint, provided the layout docks
it beside the transcript (the fullscreen layout, which each drawing's
`viewport` reports), the terminal is wide enough (144 columns when the person
never chose, 110 when they kept it open before) and file checkpointing is on.
A person who closed it is left alone. A subagent's edit or a shell command
never makes the first ask, and nothing opens by itself where the surface does
not report its layout or the session started in no repository. A docked pane
fetches before it opens, as the built-in panel primes its data, so it lands on
`Loading diff…` only when a fetch was already running.
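
A minimal sketch of how a wheel tick is routed between the list and the hunks.
The row counts are the ones above; `PaneScroll`, `onWheel`, its parameters and
the clamping at both ends are hypothetical, not the plugin's own code.

```typescript
// Hypothetical state: the first visible row of the hunks and of the file list.
type PaneScroll = { hunkTop: number; listTop: number };

const LIST_ROWS = 8; // rows the file list shows at once
const HUNK_ROWS_PER_TICK = 3;

// Assumption: offsets stay within [0, max].
function clampTo(value: number, max: number): number {
  return Math.min(Math.max(value, 0), Math.max(max, 0));
}

// Hypothetical handler: `ticks` is negative when scrolling up.
function onWheel(
  state: PaneScroll,
  ticks: number,
  overList: boolean,
  fileCount: number,
  maxHunkTop: number,
): PaneScroll {
  if (overList && fileCount > LIST_ROWS) {
    // The list overflows and the wheel is over it: one file a tick.
    return { ...state, listTop: clampTo(state.listTop + ticks, fileCount - LIST_ROWS) };
  }
  // Otherwise the hunks move under the pinned header and list.
  return { ...state, hunkTop: clampTo(state.hunkTop + ticks * HUNK_ROWS_PER_TICK, maxHunkTop) };
}
```

A list that fits in its eight rows has nothing to scroll, so the wheel over it
moves the hunks.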

A background session is fullscreen even where the `tui` setting is
`default`. There the pane opens by itself only if the person kept it open
before; `/diff` opens it as it does anywhere else.
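
Taken together, the conditions on the first edit read roughly as the predicate
below. It is a sketch: the thresholds come from the text, while `FirstEdit`,
its fields and `asksToOpen` are hypothetical names.

```typescript
// Hypothetical: what the person last did with the pane.
type PastChoice = "never" | "kept-open" | "closed";

// Hypothetical summary of the session at its first successful edit.
interface FirstEdit {
  fromMainLoop: boolean; // false for a subagent's edit
  docks: boolean | undefined; // undefined: the surface does not report its layout
  startedInRepo: boolean;
  checkpointing: boolean;
  backgroundDefaultTui: boolean; // background session with `tui` set to `default`
  choice: PastChoice;
  columns: number;
}

function asksToOpen(edit: FirstEdit): boolean {
  if (!edit.fromMainLoop || edit.docks !== true) return false;
  if (!edit.startedInRepo || !edit.checkpointing) return false;
  if (edit.choice === "closed") return false; // left alone
  if (edit.backgroundDefaultTui && edit.choice !== "kept-open") return false;
  // A past choice to keep the pane open lowers the width it needs.
  return edit.columns >= (edit.choice === "kept-open" ? 110 : 144);
}
```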

An open nobody asked for starts its own fetch, after any fetch already
running. It opens the pane only if that fetch succeeds and lists a file, and
the person has not opened or closed the pane in the meantime, so it never
lands on an empty state such as `No changes this session` or
`Diff unavailable`. When it does not open the pane, it asks again: as soon as
that fetch ends if an edit or shell command landed during it, otherwise at the
next edit or shell command that lands. Either ask is held during the wait
after a slow fetch, described below.

An open the engine leaves waiting undrawn is withdrawn, so no later resize
seats it, and the next edit or shell command that lands asks again. An open
answered `no-surface` (nothing that draws it is attached yet, as before a
host's page attaches) is kept instead: `/diff` says so, nothing polls or
refreshes while no one sees the pane, and its first drawing reads the
repository again and counts the pane as shown.

A resumed or continued session whose transcript already holds such an edit
opens the pane on the same terms as soon as the width is known. The built-in
opens on the history it restores even when the tree lists nothing; this pane
leaves that case to the next edit or shell command that lands.
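
The decision at the end of such a fetch can be sketched as follows.
`FetchOutcome`, `afterUnaskedFetch` and the step names are hypothetical.

```typescript
// Hypothetical: what an open nobody asked for learns when its fetch ends.
interface FetchOutcome {
  succeeded: boolean;
  fileCount: number;
  personToggled: boolean; // opened or closed the pane during the fetch
  changeLandedDuringFetch: boolean; // an edit or shell command landed meanwhile
}

type NextStep = "open" | "ask-again" | "await-next-change";

function afterUnaskedFetch(outcome: FetchOutcome): NextStep {
  // Only a successful, non-empty listing opens, so no empty state shows,
  // and only if the person has not opened or closed the pane meanwhile.
  if (outcome.succeeded && outcome.fileCount > 0 && !outcome.personToggled) return "open";
  // Ask again if a change landed during the fetch, else at the next one.
  return outcome.changeLandedDuringFetch ? "ask-again" : "await-next-change";
}
```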

Under the fullscreen layout, a terminal under 110 columns gets the built-in's
line asking for a wider one, and nothing opens. Without that layout
(`CLAUDE_CODE_NO_FLICKER=0`, which `/diff` learns from the command's
`presentation`) the pane opens inline at any width, focused and as tall as its
content (the open's `rows`), in the built-in dialog's shape: the title, the
count, five file rows at a time around the selected one, and the key hints.
The selected row is marked `❯` and is where the focus ring starts; the plugin
follows the ring's walk through `ui.focus` and re-centres the rows as the
built-in does. Enter shows that file's hunks alone; Escape backs out to the
list and then closes, leaving `Diff dialog dismissed`. Toasts show while the
dialog is up, as they do beside the docked pane.

A file's ask button arms that file: its hunks ride your next prompt as
context, once. A past turn's files have no ask button.
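
One way to pick the dialog's five rows is to centre on the selection and slide
the window inward at either end of the list. This is a sketch; `visibleRows`
is a hypothetical helper.

```typescript
// Hypothetical: indices of the file rows the dialog shows.
function visibleRows(selected: number, count: number, rows = 5): number[] {
  // Centre on the selection; never run past either end.
  const start = Math.max(0, Math.min(selected - Math.floor(rows / 2), count - rows));
  const end = Math.min(start + rows, count);
  return Array.from({ length: end - start }, (_, i) => start + i);
}

visibleRows(6, 12); // [4, 5, 6, 7, 8]
visibleRows(11, 12); // [7, 8, 9, 10, 11]
```

After re-centring the rows, the plugin lands the ring where the selected row
now sits.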

The pane compares the working tree against one of three bases: HEAD, split at
the session's start (the default); plain HEAD; or the merge-base with the
default branch. The start is the one the engine gives in `$.session.usage()`,
so a resumed session keeps its original start and `/clear` begins anew. The
base line under the header names any base other than the session's, and the
choice is kept per repository in the plugin's store.

A picker shows one earlier turn's edits instead of the working tree, read from
the session's messages. It lists 63 turns at most, in pages: its label counts
them, and a turn at either end of the list says so when picking it moves the
list on.

Files that changed before the session started (judged by their timestamp,
among the paths already dirty when the pane first read the repository) and
noise (lockfiles, generated and test files) are listed apart and folded until
asked for; a rename is listed as git prints it. Where the session has no git
repository, `/diff` says so and opens nothing; it still closes a pane that is
open.
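
A minimal sketch of how a changed file could be sorted into those groups. The
noise patterns are samples, and the names `ChangedFile` and `groupOf` are
hypothetical.

```typescript
// Hypothetical row: a changed path and its modification time.
interface ChangedFile {
  path: string;
  mtimeMs: number;
}

type FileGroup = "session" | "listed-apart";

// Sample patterns only, not the plugin's list.
const NOISE = [/(^|\/)package-lock\.json$/, /\.lock$/, /(^|\/)dist\//, /\.test\.[jt]sx?$/];

function groupOf(
  file: ChangedFile,
  dirtyAtFirstRead: Set<string>,
  sessionStartMs: number,
): FileGroup {
  const noise = NOISE.some((pattern) => pattern.test(file.path));
  // Older than the session, and already dirty when the pane first looked.
  const beforeSession = dirtyAtFirstRead.has(file.path) && file.mtimeMs < sessionStartMs;
  return noise || beforeSession ? "listed-apart" : "session";
}
```

The timestamp alone would not do: a file moved later in the session keeps its
old modification time, but its new path was not dirty at the first read.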

A session has the repository it started in and those of the folders added to it
(`/add-dir`, `--add-dir`), but Claude Code doesn't count a folder as added when
the session can already reach it. A session that started in no repository also
has the repositories below its folder: those where Claude edited files, then any
directly inside the folder, unless that folder is the person's home. With more
than one repository, the pane has a tab for each at its top, or a menu where
there are too many. A click shows a repository, and so do the left and right
arrows while the pane has the keyboard. A turn's edits span all repositories, so
no tab is marked while they show.

The pane runs git itself only in the repository the session started in, because
git obeys a repository's own settings, which can start other programs. It reads
any other repository through `$.vcs.diff`, which refuses some: for example, one
the person hasn't trusted, if its settings are unusual or commands run in a
sandbox. The pane then says `Diff unavailable`, with the reason.
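
As a rough sketch of that split, with both readers passed in as stand-ins:
`DiffAnswer`, `paneBody` and the synchronous callbacks are hypothetical, not
the shape of `$.vcs.diff`.

```typescript
// Hypothetical answer shape, standing in for what `$.vcs.diff` returns.
type DiffAnswer = { kind: "patch"; text: string } | { kind: "refused"; reason: string };

function paneBody(
  repo: string,
  startRepo: string | null,
  runGit: (repo: string) => string, // hypothetical direct git read
  vcsDiff: (repo: string) => DiffAnswer, // hypothetical engine-mediated read
): { text: string; reason?: string } {
  // Git runs directly only where the session started.
  if (repo === startRepo) return { text: runGit(repo) };
  const answer = vcsDiff(repo);
  // A refusal shows the label, with the reason.
  return answer.kind === "patch"
    ? { text: answer.text }
    : { text: "Diff unavailable", reason: answer.reason };
}
```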

Where a mod's `vcs.detect` hook names a system other than git and a
`vcs.diff` hook answers for it, the pane reads that system under the same
caps: the rows from a stat-only answer, the hunks by path. When no hook
answers, it looks for git. An `unknown` answer shows as `Diff unavailable`
with its reason, and the next `/diff` chooses anew, as it does where nothing
was found. The default branch is offered as a base when the working copy names
one, unless `default` is unknown at that choice. While the pane shows, the
poll asks for the copy's `revision` every 30 seconds and after each turn.
Invisible characters are dropped from an answer's names, label and reason, and
ask refers to a file as "a file" when its name holds an invisible character or
an angle bracket. A patch is handled the same way as one from git.
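
The name handling can be sketched in two small helpers. The set of characters
treated as invisible (zero-width, bidirectional controls, byte order mark) is
an assumption, as are the names `visibleText` and `askLabel`.

```typescript
// Assumption: a sample of invisible characters, not the plugin's full set.
const INVISIBLE = /[\u200B-\u200F\u202A-\u202E\u2060-\u2064\uFEFF]/g;

// Hypothetical: applied to an answer's names, label and reason.
function visibleText(text: string): string {
  return text.replace(INVISIBLE, "");
}

// Hypothetical: how ask names the file it attaches.
function askLabel(fileName: string): string {
  const suspicious = visibleText(fileName) !== fileName || /[<>]/.test(fileName);
  return suspicious ? "a file" : fileName;
}
```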

Git runs when the built-in panel's would. Nothing runs at the session's start.
One `git rev-parse` runs, at the root `vcs.detect` named at the start, when
`/diff` or the first edit that may open the pane first needs the repository
(an answer of no repository is kept too, until `/clear` or `/resume` forgets
it). The working tree is read only by a fetch for an open pane after an edit
that landed or a shell command that ran, or by the fetch before a pane opens.

The bundled build guards these reads in several cases: where the sandbox is
on, was asked for in any settings tier, or ran this session; in scrub mode;
where the cloud, a runner other than the self-hosted runner, or Remote Control
started the session; where Desktop withholds the folder's settings; or where a
settings file in any tier can't be read. There, every git command that may
read the working tree first switches off the filter drivers named in the
repository's own config, and does not run when that config cannot be read in
full, has an `includeIf` other than `gitdir:` or `gitdir/i:`, names a git-lfs
extension, or names a driver that cannot be switched off. A file under a
driver it switches off shows `No diff content`, since its hunks would show the
file's plain text against the form git stores. A kill switch in the bundled
build turns this protection off, and git then runs the repository's filter
drivers.

Two kinds of read have no counterpart in the built-in. One is a `git status`
at a pane's first fetch, which stands in for the change time the built-in
dates a moved file by. The other is the fetches an open nobody asked for
repeats after its first fetch did not open the pane: one after a later edit or
shell command that lands (several during a wait count as one), and one more
when one landed during a fetch.
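
One way to switch the filter drivers off is to override each one with empty
commands through `git -c`. The sketch takes config keys as
`git config --list --name-only` prints them (section names in lower case).
`planGit` is hypothetical. It refuses a driver name that holds `=` or a
newline, the names Claude Code's worktree creation says it cannot neutralize.

```typescript
type GitPlan = { kind: "run"; flags: string[] } | { kind: "refuse"; reason: string };

// Hypothetical: `keys` is null when the config could not be read in full.
function planGit(keys: string[] | null): GitPlan {
  if (keys === null) return { kind: "refuse", reason: "config unreadable" };
  const drivers: string[] = [];
  for (const key of keys) {
    const include = /^includeif\.(.*)\.path$/.exec(key);
    if (include && !/^gitdir(\/i)?:/.test(include[1])) {
      return { kind: "refuse", reason: "unsupported includeIf" };
    }
    if (key.startsWith("lfs.extension.")) return { kind: "refuse", reason: "git-lfs extension" };
    const filter = /^filter\.(.+)\.[^.]+$/s.exec(key);
    if (filter && !drivers.includes(filter[1])) drivers.push(filter[1]);
  }
  // A name with "=" or a newline can't be neutralized.
  if (drivers.some((driver) => /[=\n]/.test(driver))) {
    return { kind: "refuse", reason: "driver cannot be switched off" };
  }
  // Empty commands disable the driver; required=false keeps git from failing.
  const overrides = ["clean=", "smudge=", "process=", "required=false"];
  const flags = drivers.flatMap((driver) =>
    overrides.flatMap((setting) => ["-c", `filter.${driver}.${setting}`]),
  );
  return { kind: "run", flags };
}
```

The flags go before the subcommand, as in `git -c filter.crypt.clean= diff`,
where `crypt` is a made-up driver name.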

In a repository with commits, a fetch usually reads the whole tree twice:
one `git diff --numstat`, whose rows also give the totals, and one
`git ls-files` for untracked files. The built-in runs `--shortstat` first,
or in the same git call after a short listing of that base; this pane runs it
only after a listing too long for the host to return whole. Later fetches of
that base then run `--shortstat` first and list files only when it counts 500
changed files or fewer. The hunks of the files shown usually take one more
`git diff`, limited to their paths.
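
A minimal sketch of why `--numstat` makes `--shortstat` unnecessary: each row
is added lines, deleted lines and the path, separated by tabs, with `-` in
both counts for a binary file. `DiffTotals` and `totalsFromNumstat` are
hypothetical names.

```typescript
// Hypothetical totals, the same figures `--shortstat` reports.
interface DiffTotals {
  files: number;
  added: number;
  deleted: number;
}

function totalsFromNumstat(output: string): DiffTotals {
  const totals: DiffTotals = { files: 0, added: 0, deleted: 0 };
  for (const row of output.split("\n")) {
    if (row === "") continue; // trailing newline
    const [added, deleted] = row.split("\t");
    totals.files += 1;
    // A binary file counts as changed but adds no line counts.
    if (added !== "-") totals.added += Number(added);
    if (deleted !== "-") totals.deleted += Number(deleted);
  }
  return totals;
}
```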

Unlike the built-in, the pane waits after a slow fetch. When a fetch's reads,
not counting the hunks, took longer than 150 ms (the delay that already groups
refreshes), the next fetch caused by an edit, a command or a moved HEAD waits,
once the fetch ends, as long as those reads took, at most 30 seconds. After a fetch that read
nothing because git timed out, it waits at least 10 seconds, doubling with
each timeout in a row up to a minute. Changes that arrive during the wait are
read when it ends, so an open pane still ends on the latest state. Opening the
pane, `/diff`, switching the base, `/clear` and `/resume` skip this wait, but
still queue behind a fetch already running. An open nobody asked for skips it
only on its first ask: later asks hold until the wait ends, and then one runs.
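
The length of that wait can be sketched as below. The durations come from the
text; `waitAfterFetch` is a hypothetical name.

```typescript
// Hypothetical: milliseconds to hold the next edit-, command- or HEAD-driven fetch.
function waitAfterFetch(readMs: number, timeoutsInARow: number): number {
  // Slow reads: wait as long as they took, capped at 30 seconds.
  const slow = readMs > 150 ? Math.min(readMs, 30_000) : 0;
  if (timeoutsInARow === 0) return slow;
  // Timeouts: 10 s, 20 s, 40 s, then capped at a minute.
  const backoff = Math.min(10_000 * 2 ** (timeoutsInARow - 1), 60_000);
  return Math.max(slow, backoff); // at least the backoff after a timeout
}

waitAfterFetch(2_000, 0); // 2000
waitAfterFetch(5_000, 3); // 40000
```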

As in the built-in panel, files under a `Read` deny rule are left out and
counted as read-denied; files whose rules can't be checked are left out too
and counted as not shown. Ask attaches files of the repository shown; for a
file that may lie elsewhere, it says that the file can't be attached.
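
A small sketch of that filtering, assuming a hypothetical `checkRead` callback
with three verdicts in place of the real `tool.check` call; `filterReadable`
is a hypothetical name too.

```typescript
// Hypothetical verdicts, standing in for the engine's permission check.
type ReadVerdict = "allowed" | "denied" | "unchecked";

function filterReadable(paths: string[], checkRead: (path: string) => ReadVerdict) {
  const shown: string[] = [];
  let readDenied = 0;
  let notShown = 0;
  for (const path of paths) {
    const verdict = checkRead(path);
    if (verdict === "allowed") shown.push(path);
    else if (verdict === "denied") readDenied += 1;
    else notShown += 1; // rules couldn't be checked: left out as well
  }
  return { shown, readDenied, notShown };
}
```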

`hooks/register.ts` is the module; everything under `hooks/` is its parts.

## What it hooks

| event | what the hook does |
| --- | --- |
| `session.start` | Binds the engine once and registers `/diff` (a session where another `/diff` is listed leaves the plugin idle); asks `vcs.detect` for the git root its directory is under and keeps it through `/clear` and `/resume` (the directory itself where none is named); runs no git, since `/diff` or the first edit pins the repository there when it comes; off its dispatch, reads the transcript and, for a resumed session whose turns edited files, opens the pane as the first edit would. |
| `ui.render` of `PromptHint` | Reads the terminal's width and whether its layout docks a pane, which decide whether the first edit opens the pane. |
| `ui.render` of `Pane` | Draws the pane: docked, the repositories' tabs, header, base line, source picker, file list and toggles over the window of hunks; inline, the dialog. |
| `command.run` of `diff` | Pins the repository when none is pinned and the pane is closed, opens or closes the pane (focused and closing on Escape without the fullscreen layout), says which, and remembers the choice; a run that starts before the last one has finished does nothing. |
| `ui.close` of the pane | Backs out of the dialog's detail view instead of closing; else remembers the person's close as `/diff`'s. |
| `ui.scroll` of the pane | Docked, moves the hunks under the pinned header and list (three rows a wheel tick, a page a page key), or the list when the wheel is over it, and keeps the engine's window still. |
| `ui.focus` in the pane | In the dialog's list, selects the file the ring lands on, re-centres the five rows on it, and lands the ring where that row now sits. |
| `ui.key` of the left and right arrows in the pane | Shows the session's previous or next repository. |
| `command.run` of `clear`, `resume` | Forgets the session's state, the pinned repository with it. `/resume` closes the pane; `/clear` leaves an open pane up and reads the repository it shows afresh. |
| `tool.call` of `Edit`, `Write`, `NotebookEdit` | After an edit that landed (not refused, not failed), refreshes an open pane. The main loop's first such edit pins the repository and asks to open the pane if the terminal has the room, checkpointing is on and it isn't a background session with `tui` set to `default`; after an ask that did not open it, any edit that lands asks again. |
| `tool.call` of `Bash`, `PowerShell` | After a command that was not refused (failed and interrupted ones included), refreshes an open pane; after an ask that did not open the pane, also asks to open it. |
| `turn.complete` | At the end of a main-loop turn with the pane seen, has the next poll ask another system's `revision` anew. |
| `prompt.submit` | Checks the armed file again, adds its hunks to the prompt's context and disarms. A task's notice, a scheduled prompt or a peer's message leaves it armed. |
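
The `prompt.submit` row amounts to a one-shot attachment, roughly as sketched
here. `PromptSource`, `onPromptSubmit` and `recheckHunks` are hypothetical.

```typescript
// Hypothetical: who a submitted prompt comes from.
type PromptSource = "person" | "task-notice" | "scheduled" | "peer";

function onPromptSubmit(
  armed: string | null,
  source: PromptSource,
  recheckHunks: (path: string) => string,
): { context: string[]; armed: string | null } {
  // Prompts the person did not write leave the file armed.
  if (armed === null || source !== "person") return { context: [], armed };
  const hunks = recheckHunks(armed);
  // The hunks join the context and the file is disarmed.
  return { context: [hunks], armed: null };
}
```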

## What it calls on `$`

`clock.after`, `clock.every`, `clock.now`, `command.register`, `env.get`
(`CLAUDE_CODE_DISABLE_FILE_CHECKPOINTING`, `CLAUDE_CODE_SESSION_KIND`,
`HOME`), `fs.list`, `fs.read`,
`fs.stat`, `process.run` (git, read-only), `session.cwd`, `session.id`,
`session.messages`, `session.root`, `settings.read`, `state.get` (the added
folders, in the engine's `rules`), `store.get`, `store.set`, `telemetry.log`,
`telemetry.mark`, `tool.check` (`Read`, `Grep`, `Glob`), `ui.close`,
`ui.focus`, `ui.invalidate`, `ui.log`, `ui.open`, `ui.resolve`, `ui.status`,
`vcs.detect`, `vcs.diff`.

`$.telemetry` is the telemetry plugin's noun; where it is absent the rows
are dropped and nothing else changes.

## Try it

```sh
claude --plugin-dir /path/to/diff
```

Then run `/diff` inside a git repository with a modified file.
